# jdtls-lsp

Java language server (Eclipse JDT.LS) for Claude Code, providing code intelligence and refactoring.

## Supported Extensions
`.java`

## Installation

### Via Homebrew (macOS)
```bash
brew install jdtls
```

### Via package manager (Linux)
```bash
# Arch Linux (AUR)
yay -S jdtls

# Other distros: manual installation required
```

### Manual Installation
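1. Download an archive from the [Eclipse JDT.LS snapshot builds](https://download.eclipse.org/jdtls/snapshots/)
2. Extract it to a directory (e.g., `~/.local/share/jdtls`)
3. Create an executable wrapper script named `jdtls` that launches the extracted server, and place it in a directory on your `PATH`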
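
Steps 2 and 3 can be sketched as a small shell function. This is a minimal sketch, assuming the download is a `.tar.gz` archive that contains its own launcher at `bin/jdtls`; check the extracted layout before relying on it. The function name `install_jdtls` and its parameters are hypothetical.

```bash
# Hypothetical helper: extract the archive and write a `jdtls` wrapper.
# Usage: install_jdtls <archive> <install_dir> <bin_dir>
install_jdtls() {
  local archive="$1" install_dir="$2" bin_dir="$3"

  mkdir -p "$install_dir" "$bin_dir" || return 1

  # Step 2: extract the archive (assumed to be a gzipped tarball).
  tar -xzf "$archive" -C "$install_dir" || return 1

  # Step 3: write a wrapper that forwards all arguments to the launcher.
  # Assumption: the archive ships a launcher at bin/jdtls.
  # $install_dir expands now; \$@ is kept literal for run time.
  cat > "$bin_dir/jdtls" <<EOF
#!/bin/sh
exec "$install_dir/bin/jdtls" "\$@"
EOF

  chmod +x "$bin_dir/jdtls"
}
```

For example, run `install_jdtls <downloaded-archive> "$HOME/.local/share/jdtls" "$HOME/.local/bin"`, assuming `~/.local/bin` is on your `PATH`. Pass an absolute install directory, since it is written into the wrapper as given. The wrapper uses `exec` so the launcher replaces the shell process and inherits its stdin and stdout directly.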

## Requirements
- Java 17 or later (JDK, not just JRE)
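
One way to check this requirement is to look for `javac`, which ships with a JDK but not a JRE, and compare its major version to the minimum. This is a minimal sketch, assuming the `javac` on your `PATH` belongs to the JDK that JDT.LS will run on. The names `jdk_major` and `MIN_JAVA` are hypothetical.

```bash
# Hypothetical setting: raise it if your JDT.LS build needs a newer JDK.
MIN_JAVA=17

# Hypothetical helper: extract the major version from a `javac -version` line.
jdk_major() {
  local version="${1#javac }"   # drop the "javac " prefix
  version="${version#1.}"       # legacy scheme: 1.8.0 means Java 8
  echo "${version%%[!0-9]*}"    # keep only the leading digits
}

if command -v javac >/dev/null 2>&1; then
  # Older JDKs print the version to stderr, so merge both streams.
  major="$(jdk_major "$(javac -version 2>&1 | grep '^javac')")"
  if [ "$major" -ge "$MIN_JAVA" ]; then
    echo "JDK $major found"
  else
    echo "JDK $major is too old; need $MIN_JAVA or later" >&2
  fi
else
  echo "javac not found; install a JDK, not just a JRE" >&2
fi
```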

## More Information
- [Eclipse JDT.LS GitHub](https://github.com/eclipse-jdtls/eclipse.jdt.ls)
- [VS Code Java Extension](https://github.com/redhat-developer/vscode-java) (uses JDT.LS)
